# Plugin marketplace CI actions

These three composite actions work together as a system. All are bot-free, and
all reuse `validate-plugins/lib/common.sh` for safety predicates (host
allowlist, shell metacharacter blocklist, quoting/`--` discipline).
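
As a minimal sketch of how those three predicates can combine, the functions
here guard a clone of an untrusted URL. The allowed hosts are the ones that the
`validate-plugins` README sets in `ALLOWED_HOSTS` for a local run. The function
names and the blocked character set are this sketch's own; the real
definitions live in `common.sh` and may differ.

```shell
# Hypothetical helper. Host allowlist: accept only https URLs on known hosts.
# The host list matches ALLOWED_HOSTS in the validate-plugins README.
host_allowed() {
  case $1 in
    https://github.com/* | https://gitlab.com/* | https://bitbucket.org/*) return 0 ;;
    *) return 1 ;;
  esac
}

# Hypothetical helper. Blocklist: succeed if the value contains a shell
# metacharacter or whitespace. The character set is an illustrative subset.
has_metachar() {
  case $1 in
    *';'* | *'&'* | *'|'* | *'$'* | *'`'* | *'<'* | *'>'* | *'('* | *')'*)
      return 0 ;;
    *[[:space:]]*) return 0 ;;
    *) return 1 ;;
  esac
}

# Hypothetical helper. Quote every expansion and pass `--` so that a value
# starting with "-" cannot be parsed as a git option.
safe_clone() {
  if ! host_allowed "$1" || has_metachar "$1"; then
    echo "rejected URL: $1" >&2
    return 1
  fi
  git clone --depth 1 -- "$1" "$2"
}
```

Matching the host together with its trailing `/` rejects lookalikes such as
`https://github.com.evil.example/` and `https://github.com@evil.example/`.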

| Action | Role | Permissions | Secret |
|---|---|---|---|
| [`validate-plugins`](validate-plugins/) | **Gate**: checks invariants I1–I11 and runs `claude plugin validate` on the marketplace and changed plugins | `contents: read` | None |
| [`bump-plugin-shas`](bump-plugin-shas/) | **Maintenance loop**: discovers stale external SHAs, validates each plugin at its new HEAD inline, and opens one PR | `contents: write`, `pull-requests: write` | None |
| [`scan-plugins`](scan-plugins/) | **Policy layer**: Claude-based safety review of changed external plugins; non-blocking by default | `contents: read` | `ANTHROPIC_API_KEY` (graceful no-op if unset) |
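
The discovery step of the maintenance loop can be sketched as a comparison
between each pinned SHA and the remote's current HEAD. The function names and
the `name url sha` input format are assumptions for illustration, not the
format `bump-plugin-shas` actually reads.

```shell
# Hypothetical helper: print the commit SHA that the remote's HEAD points to.
# stdin is detached so git cannot consume the caller's input lines.
remote_head() {
  git ls-remote -- "$1" HEAD </dev/null | cut -f1
}

# Hypothetical helper: read "name url pinned_sha" lines (assumed format) on
# stdin and print "name old_sha new_sha" for each entry that is out of date.
# Entries whose remote cannot be resolved are skipped.
list_stale() {
  while read -r name url pinned; do
    latest=$(remote_head "$url")
    if [ -n "$latest" ] && [ "$latest" != "$pinned" ]; then
      printf '%s %s %s\n' "$name" "$pinned" "$latest"
    fi
  done
}
```

Each printed entry would then be validated at its new SHA before being included
in the single PR.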

See each action's README for its inputs and outputs, and
`validate-plugins/RELEASING.md` for SHA-pinning guidance. Consumers MUST pin
`uses:` to a full commit SHA rather than a branch or tag.
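
One way a consumer could check this rule is to list every `uses:` line that is
not pinned to a 40-character commit SHA. This is a minimal sketch:
`find_unpinned` is a hypothetical name, and it assumes unquoted `uses:` values
and exempts local `./` actions.

```shell
# Hypothetical helper: print "lineno:line" for each `uses:` entry in a workflow
# file that is neither a local action (./...) nor pinned to a 40-hex SHA.
# Assumes unquoted values; prints nothing when every entry is pinned.
find_unpinned() {
  grep -nE '^[[:space:]]*(-[[:space:]]+)?uses:' -- "$1" |
    grep -vE 'uses:[[:space:]]+(\./|[^@[:space:]]+@[0-9a-f]{40}([[:space:]]|$))' ||
    true
}
```

A CI step could then fail whenever `find_unpinned` produces any output. Tags and
branches can be moved to different commits, while a SHA always names the same
code.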
