# bump-plugin-shas

Nightly, bot-free SHA refresh for external marketplace entries. Companion to
[`validate-plugins`](../validate-plugins/).

## What it does

1. For each external entry in `marketplace.json`, resolves the upstream tracking
   target and compares it against the pinned `sha`. The target is the output of
   `git ls-remote <url> HEAD` by default, or the commit of the latest published
   GitHub release for entries flagged `releases-only` in `tracking-config`.
2. For each stale entry (up to `max-bumps`), clones at the **new** SHA and runs
   `claude plugin validate` on it, the same check `validate-plugins` step 30
   would run.
3. Entries that pass are updated in `marketplace.json`; entries that fail
   validation are skipped and listed in the run summary.
4. Commits all passing bumps to `pr-branch`, pushes, and opens (or updates) a
   single PR. The PR body links back to the workflow run as the validation
   evidence.
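
Steps 1 to 3 can be sketched as the loop below. This is a minimal model, not the
action's source: `parse_head_sha`, `bump_entries`, and the `resolve_target` /
`validate_at` callbacks are hypothetical names, the `reason` string is made up,
and it covers only entries pinned at `source.sha`.

```python
from typing import Callable


def parse_head_sha(ls_remote_output: str) -> str:
    """Hypothetical helper: pick the SHA of the exact `HEAD` ref."""
    for line in ls_remote_output.splitlines():
        sha, _, ref = line.partition("\t")  # each line is "<sha>\t<ref>"
        if ref == "HEAD":
            return sha
    raise ValueError("no HEAD ref in ls-remote output")


def bump_entries(
    entries: list[dict],
    resolve_target: Callable[[dict], str],  # hypothetical: HEAD or release commit
    validate_at: Callable[[dict, str], bool],  # hypothetical: clone + validate
    max_bumps: int = 20,
) -> tuple[list[dict], list[dict]]:
    """Update passing entries in place; return (bumped, skipped)."""
    bumped: list[dict] = []
    skipped: list[dict] = []
    attempted = 0
    for entry in entries:
        old_sha = entry["source"]["sha"]
        new_sha = resolve_target(entry)
        if new_sha == old_sha:
            continue  # pin is current, nothing to do
        if attempted >= max_bumps:
            break  # step 2: stale entries, up to `max-bumps`
        attempted += 1
        if validate_at(entry, new_sha):
            entry["source"]["sha"] = new_sha
            bumped.append(
                {"name": entry["name"], "old_sha": old_sha, "new_sha": new_sha}
            )
        else:
            # The old pin is left untouched when validation fails.
            skipped.append({"name": entry["name"], "reason": "validation failed"})
    return bumped, skipped
```

The pin is only rewritten after validation at the new SHA succeeds, so an
upstream commit that fails validation never reaches the PR.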

## Why no bot

PRs opened by the default `GITHUB_TOKEN` do not trigger `on: pull_request`
workflows (GitHub's recursion guard). Rather than use a GitHub App to work
around that, this action **runs the validation inline before opening the PR**,
so the bump workflow run itself is the CI evidence. The consuming workflow
needs only `permissions: {contents: write, pull-requests: write}`: no app
install and no secrets beyond the default token.

## Usage

> **Always pin to a commit SHA, never `@main`.** See `../validate-plugins/RELEASING.md`.

```yaml
# .github/workflows/bump-plugin-shas.yml
name: Bump Plugin SHAs
on:
  schedule:
    - cron: '23 7 * * *'
  workflow_dispatch:

permissions:
  contents: write
  pull-requests: write

jobs:
  bump:
    runs-on: ubuntu-latest
    steps:
      - uses: actions/checkout@v4
      - uses: anthropics/claude-plugins-community/.github/actions/bump-plugin-shas@<PINNED-SHA>
        with:
          marketplace-path: .claude-plugin/marketplace.json
          max-bumps: 20
          # optional: entries that track release tags instead of HEAD
          tracking-config: .github/bump-tracking.json
```

With `tracking-config` set, the named file (committed in the caller repo) looks
like:

```json
{"releases-only": ["some-plugin", "another-plugin"]}
```
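
An unset `tracking-config` means every entry tracks HEAD, while a path that is
set but missing or malformed fails the run. A minimal sketch of that contract,
checking the file against the `{"releases-only": ["name", ...]}` shape
(`load_releases_only` and the error messages are hypothetical):

```python
import json
from pathlib import Path


def load_releases_only(workspace: str, tracking_config: str) -> set[str]:
    """Hypothetical loader: return the names flagged `releases-only`."""
    if not tracking_config:
        return set()  # input unset: every entry tracks HEAD
    # The path is resolved from the workspace root ($GITHUB_WORKSPACE).
    path = Path(workspace) / tracking_config
    try:
        data = json.loads(path.read_text(encoding="utf-8"))
    except (OSError, ValueError) as exc:  # missing file or invalid JSON
        raise RuntimeError(f"cannot read tracking-config {path}: {exc}") from exc
    names = data.get("releases-only") if isinstance(data, dict) else None
    # Expected shape: {"releases-only": ["name", ...]}
    if not isinstance(names, list) or not all(isinstance(n, str) for n in names):
        raise RuntimeError(f"malformed tracking-config {path}")
    return set(names)
```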

## Inputs

| Input | Default | Notes |
|---|---|---|
| `marketplace-path` | `.claude-plugin/marketplace.json` | marketplace file whose pins are refreshed |
| `max-bumps` | `20` | cap on bumps per run |
| `allowed-hosts` | `github.com gitlab.com bitbucket.org` | same SSRF allowlist as `validate-plugins` |
| `sha-exempt` | `""` | names of deliberately unpinned plugins to skip (otherwise the nightly run re-pins them); same list as `validate-plugins` |
| `freeze-shas` | `""` | names of PINNED plugins to hold at their current `source.sha` (the bump is skipped), e.g. a security freeze pending an upstream fix-forward. Distinct from `sha-exempt`: a frozen entry keeps its SHA, an exempt one has none. Remove the name to resume bumping. A listed name that matches no pinned entry, or that falls outside `[a-z0-9-]{2,64}`, is surfaced as a workflow `::warning` (the pin is **not** protected), so a mistyped freeze can't fail silently. |
| `tracking-config` | `""` | optional path to a JSON tracking-policy file in the caller's checkout (resolved from the workspace root, `$GITHUB_WORKSPACE`), shaped `{"releases-only": ["name", ...]}`. Listed entries bump to the **commit the latest published GitHub release's tag currently points at** (`releases/latest`: drafts and prereleases are excluded, and annotated tags are dereferenced). The release is the *source repo's* latest, so for a `path:` subdir entry it is the whole repo's release. **github.com sources only**: a flagged GitLab or Bitbucket entry is skipped with a warning and its pin never advances. If there is no published release (HTTP 404), the pin is held quietly and recorded in `skipped`; any other lookup failure (rate limit, transport error) produces a loud per-entry skip naming the HTTP status. Lookups use `github-token`. Note: a private or renamed upstream returns a *masked* 404, indistinguishable from having no releases, and is also held quietly. Bumps are **forward-only**: a "latest" release that is not ahead of the current pin (chronological back-patch, deleted release) is refused. `freeze-shas` takes precedence, so a name in both lists stays frozen. Unlike `freeze-shas` (a hard hold), `releases-only` still auto-bumps, gated on the developer cutting a release. A listed name matching no pinned entry warns (either a typo, or the entry's add-PR hasn't merged yet, which is harmless). A path that is SET but missing or malformed **fails the whole run** (unlike `freeze-shas`, whose misconfigurations only warn), so add the file and the input in the same PR. Empty (default) means every entry tracks HEAD, exactly as if this input did not exist. |
| `claude-cli-version` | `latest` | **pin in your workflow** |
| `npm-registry` | `""` | optional internal mirror |
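| `pr-branch` | `bump/plugin-shas` | branch the passing bumps are committed to |
| `base-branch` | repo default branch | branch the bump PR targets |
| `github-token` | `${{ github.token }}` | token for GitHub access, including release lookups |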
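
The interaction between `sha-exempt`, `freeze-shas`, and `tracking-config` is
easier to see as code. The sketch below restates the table's rules; the function
names and return labels are hypothetical.

```python
import re
from urllib.parse import urlparse

NAME_RE = re.compile(r"[a-z0-9-]{2,64}")


def tracking_mode(name: str, url: str, sha_exempt: set[str],
                  freeze_shas: set[str], releases_only: set[str]) -> str:
    """Hypothetical: decide how one entry is tracked."""
    if name in sha_exempt:  # deliberately unpinned: skipped
        return "exempt"
    # A freeze wins over releases-only, but only for a well-formed name.
    if name in freeze_shas and NAME_RE.fullmatch(name):
        return "frozen"
    if name in releases_only:
        if urlparse(url).hostname != "github.com":
            return "skip-non-github"  # warned; the pin never advances
        return "release"
    return "head"


def unprotected_freezes(freeze_shas: set[str], pinned: set[str]) -> list[str]:
    """Hypothetical: freeze names that should raise a `::warning`."""
    return sorted(n for n in freeze_shas
                  if n not in pinned or not NAME_RE.fullmatch(n))


def release_decision(http_status: int, ahead_of_pin: bool = False) -> str:
    """Hypothetical: act on a `releases/latest` lookup for one entry."""
    if http_status == 404:
        return "hold"  # no release, or a masked 404: held quietly
    if http_status != 200:
        return f"skip: HTTP {http_status}"  # loud per-entry skip
    # Forward-only: a release not ahead of the current pin is refused.
    return "bump" if ahead_of_pin else "refuse"
```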

## Outputs

| Output | Description |
|---|---|
| `bumped` | JSON array of `{name, old_sha, new_sha}` |
| `skipped` | JSON array of `{name, reason}` |
| `pr-url` | URL of the bump PR (empty if nothing to bump) |
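
A later step can consume these outputs, for example to post a short report. A
minimal sketch, assuming the three values arrive as strings and that an empty
string should be read as an empty array (`summarize` and its line format are
hypothetical):

```python
import json


def summarize(bumped_json: str, skipped_json: str, pr_url: str) -> str:
    """Hypothetical: render the action's outputs as plain text."""
    lines = []
    # Assumption: an empty output string is treated as "[]".
    for item in json.loads(bumped_json or "[]"):
        old, new = item["old_sha"][:7], item["new_sha"][:7]  # short SHAs
        lines.append(f"bumped {item['name']}: {old} -> {new}")
    for item in json.loads(skipped_json or "[]"):
        lines.append(f"skipped {item['name']}: {item['reason']}")
    # pr-url is empty when there was nothing to bump.
    lines.append(f"PR: {pr_url}" if pr_url else "no PR opened")
    return "\n".join(lines)
```

Give the action step an `id` and pass `steps.<id>.outputs.bumped` and the others
to the consuming step through `env:` rather than interpolating them into a
`run:` script, since plugin names are contributor-controlled.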

## Security

Same posture as `validate-plugins` step 30: contributor-controlled `url` and
`path` values are validated against the host allowlist and metacharacter
blocklist before any shell use; all interpolations are quoted and placed after
`--` markers; the clone target path is index-derived (never name-derived); and
only `claude plugin validate` runs against cloned content, so no code from the
cloned repo is executed.
