# owner-liveness-sweep

Corpus-wide sweep that checks source availability and owner identity for the
marketplace's external github.com entries. Report-only: findings go to the
step summary and a findings JSON file; the sweep never edits the marketplace
and never removes an entry.

## What it detects

| Class | Meaning | Severity |
|---|---|---|
| `identity_changed` | A recorded owner login now resolves to a **different GitHub account id** than the one in the committed baseline. Account ids are stable for the life of an account, so a mismatch means the login was released and re-registered. Every entry under it needs review before any further bumps. | Fails the run |
| `owner_missing` | An owner login that no longer resolves (deleted or renamed away). Split by disposition: `verify-successor` when the owner's repos still resolve at a canonical successor location (typically a publisher rebrand or transfer; verify the successor, then refresh and re-pin the listing), or `review` when none of the repos resolve either (review the entries themselves). | Reported |
| `repo_moved` | A repository whose canonical `nameWithOwner` no longer matches the listed owner (redirect after a rename or transfer). Review and refresh the listed URL. | Reported |
| `repo_missing` | A repository that no longer resolves (deleted or made private). | Reported |
| `unbaselined` | A live owner not yet in the baseline (normal after new entries merge). Added by `refresh`. | Info |
| `baseline_orphans` | Baseline owners whose entries have left the corpus. Pruned by `refresh`. | Info |
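
The per-owner and per-repo decisions in the table can be sketched as two
small functions. This is a minimal illustration, not the contents of
`sweep.sh`: the function names, their arguments, the `ok` result, and the
`class:disposition` output format are all hypothetical, and the lookups are
assumed to have already happened.

```bash
# Hypothetical helpers; names, arguments and output format are assumptions.

# Lowercase a string so logins compare case-insensitively.
lower() { printf '%s' "$1" | tr '[:upper:]' '[:lower:]'; }

# classify_owner RECORDED_ID LIVE_ID REPOS_RESOLVE
#   RECORDED_ID    id in the baseline, empty if the owner is not baselined
#   LIVE_ID        id the login resolves to now, empty if it does not resolve
#   REPOS_RESOLVE  "yes" if any of the owner's repos still resolve
classify_owner() {
  local recorded="$1" live="$2" repos_resolve="$3"
  if [ -z "$live" ]; then
    # Login is gone: the disposition depends on whether the repos survived.
    if [ "$repos_resolve" = yes ]; then
      echo "owner_missing:verify-successor"
    else
      echo "owner_missing:review"
    fi
  elif [ -z "$recorded" ]; then
    echo "unbaselined"
  elif [ "$recorded" != "$live" ]; then
    echo "identity_changed"
  else
    echo "ok"
  fi
}

# classify_repo LISTED_OWNER CANONICAL_NAME_WITH_OWNER
#   The second argument is empty when the repo does not resolve.
classify_repo() {
  local listed="$1" canonical="$2"
  if [ -z "$canonical" ]; then
    echo "repo_missing"
  elif [ "$(lower "${canonical%%/*}")" != "$(lower "$listed")" ]; then
    # The owner half of "owner/name" differs from the listed owner.
    echo "repo_moved"
  else
    echo "ok"
  fi
}

classify_owner 101 202 yes              # identity_changed
classify_repo old-org new-org/plugin    # repo_moved
```

`baseline_orphans` is left out because it compares the baseline against the
whole corpus rather than against a single lookup.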

The per-bump companion to this sweep lives in the bump action itself
(`bump-plugin-shas` verifies each entry it is about to bump). This sweep
covers the whole corpus, including every entry that is *not* being bumped,
so it catches drift that a per-bump gate never sees.

## Baseline

`.github/owner-baseline.json` maps each owner login (lowercased) to the
account id it resolved to when first recorded. It is maintained in two ways:

- **seed** — initial adoption: writes a fresh baseline from live results.
  Owners that don't resolve are reported, never baselined.
- **refresh** — additive-only update: adds unbaselined live owners, prunes
  orphans, and **never rewrites an existing recorded id**. It refuses to run
  while any `identity_changed` finding is present — resolve those by
  reviewing the affected entries first.
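
A rough sketch of the `refresh` rules, assuming plain `login id` text files
stand in for the JSON baseline and the live results. The `refresh_baseline`
name, the file format, the `-` marker for an unresolved owner, and the choice
to keep a recorded id for an owner that is still listed but no longer
resolves are assumptions for illustration.

```bash
# refresh_baseline BASELINE LIVE  (hypothetical helper and file format)
#   BASELINE  "login id" lines, logins already lowercased
#   LIVE      one "login id" line per owner in the corpus; id is "-" if unresolved
# Prints the new baseline, or prints nothing to stdout and fails on an id mismatch.
refresh_baseline() {
  local out
  out=$(awk '
    # First file: remember recorded ids (appending "" forces string comparison).
    FILENAME == ARGV[1] { recorded[$1] = $2 ""; next }
    {
      login = tolower($1)
      if (login in recorded) {
        if ($2 != "-" && $2 != recorded[login]) changed = 1
        keep[login] = recorded[login]   # never rewrite a recorded id
      } else if ($2 != "-") {
        keep[login] = $2                # add an unbaselined live owner
      }
    }
    # Orphans never enter keep[], so they are pruned implicitly.
    END {
      if (changed) exit 1
      for (login in keep) print login, keep[login]
    }
  ' "$1" "$2") || {
    echo "identity_changed present; refusing to refresh" >&2
    return 1
  }
  printf '%s\n' "$out" | sort
}

# Example with made-up logins and ids.
dir=$(mktemp -d)
printf '%s\n' 'alice 101' 'gone-org 303' > "$dir/baseline"
printf '%s\n' 'Alice 101' 'bob 202' 'ghost -' > "$dir/live"
refresh_baseline "$dir/baseline" "$dir/live"
# alice 101
# bob 202
rm -rf "$dir"
```

In this sketch, passing `/dev/null` as the baseline behaves like `seed`:
every resolving owner is recorded and unresolved ones are skipped.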

Local run (repo root):

```bash
# Refresh the baseline from live results
MARKETPLACE_PATH=.claude-plugin/marketplace.json \
BASELINE_PATH=.github/owner-baseline.json \
MODE=refresh \
bash .github/actions/owner-liveness-sweep/scripts/sweep.sh
# Then open a PR with the updated baseline
```

## Tests

`test-sweep.sh` is hermetic (PATH-shimmed `gh`, fixture GraphQL responses, no
network). It is wired into `validate-plugins.yml` alongside the bump action's
suites.
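
A minimal sketch of the PATH-shim technique: a fake `gh` placed first on
`PATH` answers with a fixture instead of calling the API. The
`SWEEP_FIXTURE` variable, the `lookup_owner` and `run_hermetic` helpers, the
query shape, and the fixture contents are hypothetical and may differ from
what `test-sweep.sh` does.

```bash
shim_dir=$(mktemp -d)
trap 'rm -rf "$shim_dir"' EXIT

# Fake `gh`: ignores its arguments and prints the fixture file.
# SWEEP_FIXTURE is a hypothetical variable, not a gh setting.
cat > "$shim_dir/gh" <<'EOF'
#!/bin/sh
cat "$SWEEP_FIXTURE"
EOF
chmod +x "$shim_dir/gh"

# Canned GraphQL response with a made-up account id.
cat > "$shim_dir/owner.json" <<'EOF'
{"data":{"repositoryOwner":{"id":"fixture-id-1"}}}
EOF

# Code under test (assumed query shape): look up an owner's id by login.
lookup_owner() {
  gh api graphql -f login="$1" \
    -f query='query($login: String!) { repositoryOwner(login: $login) { id } }'
}

# Run the lookup in a subshell so the PATH change does not leak out.
run_hermetic() (
  export PATH="$shim_dir:$PATH"
  export SWEEP_FIXTURE="$shim_dir/owner.json"
  lookup_owner "$1"
)

run_hermetic alice   # {"data":{"repositoryOwner":{"id":"fixture-id-1"}}}
```

Because the shim is resolved through `PATH`, the code under test needs no
test-only branches.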
