# scan-plugins

Claude-based policy/safety scan of changed external marketplace entries.
Companion to [`validate-plugins`](../validate-plugins/) and
[`bump-plugin-shas`](../bump-plugin-shas/).

**Non-blocking by default.** Findings surface as `::warning` annotations and a
step-summary table. Set `fail-on-findings: true` to make policy failures, and
entries that could not be reviewed, fail the job.

**Bot-free.** Needs only Anthropic API auth: either an `ANTHROPIC_API_KEY`
secret or [Workload Identity Federation](https://github.com/anthropics/claude-code-action/blob/main/docs/setup.md)
inputs (`anthropic-federation-rule-id` etc.), which exchange the calling job's
GitHub OIDC token for a short-lived access token (no static key). If neither
is set, the AI review is skipped gracefully, so you can add the workflow
everywhere and roll auth out incrementally.
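
A minimal sketch of that decision, using the input names from the Inputs
table. `auth_mode` is a hypothetical helper; it raises an error when the
inputs break the rules on this page (set one or the other, not both, and both
IDs are required with the federation rule).

```python
def auth_mode(inputs: dict) -> str:
    """Hypothetical helper: return 'wif', 'api-key' or 'skip'."""
    key = inputs.get("anthropic-api-key", "")
    rule = inputs.get("anthropic-federation-rule-id", "")
    if key and rule:
        # Set one or the other, not both.
        raise ValueError("set a static key or WIF inputs, not both")
    if rule:
        # Both IDs are required alongside the federation rule.
        for name in ("anthropic-organization-id", "anthropic-service-account-id"):
            if not inputs.get(name):
                raise ValueError(f"{name} is required with WIF")
        return "wif"
    # No credentials: the AI review is skipped.
    return "api-key" if key else "skip"


print(auth_mode({}))  # skip
```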

## Static pin check (deterministic, auth-free)

Independently of the AI review, and even when Anthropic auth is absent, the
action statically classifies every MCP server declared in each target's
`.mcp.json` (and `plugin.json` `mcpServers`). A server whose `command` is a
package-manager runner (`npx`/`bunx`/`uvx`/`pipx`) with a **floating** spec (a
dist-tag like `@latest`, a version range, or a bare unversioned name that
isn't locally vendored) launches registry-resolved code at session start. The
entry's pinned source SHA does not pin that code.
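
A rough sketch of the idea for npm-style specs only (`npx`/`bunx`); it is not
the shipped classifier. It assumes the first non-flag argument is the package
spec and that only an exact `X.Y.Z` version counts as pinned. The function,
server and package names are hypothetical.

```python
import json
import re

NPM_RUNNERS = {"npx", "bunx"}
# Assumption: only X.Y.Z (with an optional prerelease suffix) is pinned.
EXACT_VERSION = re.compile(r"\d+\.\d+\.\d+(?:-[0-9A-Za-z.-]+)?")


def is_floating(spec: str, vendored: frozenset) -> bool:
    at = spec.rfind("@")
    if at <= 0:
        # No version part (a leading "@" is a scope): floating unless vendored.
        return spec not in vendored
    # Dist-tags ("latest") and ranges ("^1.2.0") fail the exact match.
    return EXACT_VERSION.fullmatch(spec[at + 1:]) is None


def floating_servers(mcp_json: str, vendored: frozenset = frozenset()) -> dict:
    found = {}
    for name, server in json.loads(mcp_json).get("mcpServers", {}).items():
        if server.get("command") not in NPM_RUNNERS:
            continue
        # Assumption: the first argument that isn't a flag is the spec.
        args = server.get("args", [])
        spec = next((a for a in args if not a.startswith("-")), None)
        if spec is not None and is_floating(spec, vendored):
            found[name] = spec
    return found


# Hypothetical servers and packages.
config = json.dumps({"mcpServers": {
    "a": {"command": "npx", "args": ["-y", "@acme/server@latest"]},
    "b": {"command": "npx", "args": ["-y", "@acme/server@1.2.3"]},
    "c": {"command": "bunx", "args": ["tool"]},
    "d": {"command": "node", "args": ["server.js"]},
}})
print(floating_servers(config))  # {'a': '@acme/server@latest', 'c': 'tool'}
```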

- Detection is **always on**: `::warning` per floating server, an
  `Unpinned auto-exec` column in the summary, and
  `unpinned_autoexec_runtime`/`unpinned_autoexec_specs` fields on the
  `scanned`/`pin-scanned` outputs.
- **Severity is per-consumer**: `fail-on-unpinned-autoexec: true` makes any
  non-waived floating launcher fail the job; the default only annotates.
- **Exceptions** are package-grained waivers in a repo-local file passed via
  `launch-shape-waivers` (see `action.yml` for the line format). Every
  floating spec of an entry must match an adjudicated prefix or the finding
  stands.
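
The severity and waiver rules can be sketched together as follows. This
assumes the waiver file has already been parsed into prefixes and that
matching is a plain string-prefix test; `blocks_job` and the package names are
hypothetical.

```python
def blocks_job(floating_specs, waived_prefixes, fail_on_unpinned):
    """Hypothetical helper: True if one entry's pin finding fails the job."""
    prefixes = tuple(waived_prefixes)
    # Assumption: plain prefix match. One unmatched spec keeps the finding.
    standing = [s for s in floating_specs if not s.startswith(prefixes)]
    # Without fail-on-unpinned-autoexec the finding never blocks.
    return bool(standing) and fail_on_unpinned


waivers = ["@acme/server@"]  # hypothetical waived package
print(blocks_job(["@acme/server@latest"], waivers, True))          # False
print(blocks_job(["@acme/server@latest", "tool"], waivers, True))  # True
print(blocks_job(["tool"], waivers, False))                        # False
```

In this sketch the trailing `@` matters: without it the prefix would also
cover a different package such as `@acme/server-extras`.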

Package invocations inside `skills/`, `commands/`, or `agents/` markdown are
deliberately out of scope: the agent invokes them behind a permission gate,
which is a different trust model from a session-start auto-launch.

The pin check checks out each entry with symlinks as plain files and no LFS
smudge, so it reads only the file content of the pinned commit. If an entry's
`.mcp.json`, `plugin.json` or `.claude-plugin` folder is committed as a
symlink, or a manifest is stored through Git LFS, the check does not follow or
fetch it: the entry gets a `pin-state not assessed` warning and
`assessed: false` in `pin-scanned`. The job does not fail on this, even with
`fail-on-unpinned-autoexec: true`; gate on `assessed` to block it. A bare
package name under a symlinked `node_modules` counts as floating.

Classifier logic lives in [`lib/pin-check.sh`](lib/pin-check.sh) (see its
provenance header) with golden vectors in
[`test-pin-check.sh`](test-pin-check.sh).

## The policy prompt

The bundled [`policy/prompt.md`](policy/prompt.md) is **intentionally
minimal**: it cites the public Software Directory Policy and Acceptable Use
Policy and asks for a pass/fail verdict, without enumerating specific
detection heuristics.

Organizations running this action should maintain a more detailed prompt in a
**private** location (so detection logic and regression fixtures aren't
published alongside the deployed scanner) and pass it via the `policy-prompt`
input:

```yaml
      - uses: anthropics/claude-plugins-community/.github/actions/scan-plugins@<PINNED-SHA>
        with:
          anthropic-api-key: ${{ secrets.ANTHROPIC_API_KEY }}
          policy-prompt: .github/policy/prompt.md   # repo-local, synced from private source
```

The output shape is defined in [`policy/schema.json`](policy/schema.json). The
model answers with the schema's five required fields only; anything a private
prompt asks for beyond them goes into `violations`.
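
A minimal sketch of such a strict shape check. The five field names and their
types follow the bundled `policy/prompt.md`; `policy/schema.json` is the
source of truth, and `parse_verdict` is a hypothetical helper.

```python
import json

# The five fields listed in the bundled policy/prompt.md.
FIELDS = {
    "passes": bool,
    "summary": str,
    "violations": str,  # empty string if none
    "may_make_external_network_calls": bool,
    "may_download_additional_software": bool,
}


def parse_verdict(text: str):
    """Return the verdict, or None if the answer isn't exactly a verdict."""
    try:
        data = json.loads(text)
    except json.JSONDecodeError:
        return None
    # Missing and extra keys are both rejected.
    if not isinstance(data, dict) or set(data) != set(FIELDS):
        return None
    if not all(isinstance(data[k], t) for k, t in FIELDS.items()):
        return None
    return data


print(parse_verdict('{"passes": true}'))  # None
```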

## What it does

1. Determines targets: external entries that changed vs `base-ref` (or all
   external entries if `scan-all-external: true`).
2. For each target: fetch the pinned SHA into an isolated temp dir (same
   SSRF allowlist, quoting, and `--` discipline as `validate-plugins`).
   Nothing is checked out for the review: the files are read from git objects.
3. Send the policy prompt and all the plugin's files to Claude with **no
   tools** ([`scripts/review.py`](scripts/review.py)). The model sees only the
   request: it can't read the runner, run anything or use the network.
   - A plugin with at most 1.5 MB of text goes in one request.
   - A larger plugin is sent in up to 40 parts of at most 1 MB. Every file is
     in at least one part; the file list and the manifests, hooks and MCP
     configuration at their usual paths are in every part. The plugin passes
     only if every part does. Each part is judged on its own, so a problem
     that shows only across two files in different parts can be missed.
   - Zip archives of at most 4 KB are shown as hex. Images, fonts and
     documents are listed without their content.
   - A plugin is not reviewed (see step 4) if it has any other file that isn't
     text, a submodule, a Git LFS file or other git filter, a symlink that
     doesn't lead straight to one of its own files, names that differ only in
     case, a single file with too much text for a part, more than 40 parts or
     over 5,000 files.
   - The consumer's `policy-prompt` should come from a trusted ref, not from
     the change under review.
4. Parse the JSON verdict, redact credential-shaped strings from it, and emit
   `::warning` (or `::error` if `fail-on-findings`) annotations with line
   numbers into `marketplace.json`. An entry that cannot be reviewed at all
   (clone failure, too large, error, timeout, an answer that isn't exactly a
   verdict) is listed as "not assessed" and, with `fail-on-findings`, fails
   the step instead of passing unreviewed; the log carries a short redacted
   diagnostic, never the raw model output.
5. Write a step-summary table with passes/violations and the
   network-calls/software-install flags.
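
The size limits in step 3 can be sketched as a simple greedy packing. The
packing order, decimal megabytes and ignoring the size of the file list are
assumptions, and `plan_parts` is a hypothetical helper; `scripts/review.py`
may split differently.

```python
# Assumption: MB means 10**6 bytes.
SINGLE_REQUEST = 1_500_000
PART_SIZE = 1_000_000
MAX_PARTS = 40
MAX_FILES = 5_000


def plan_parts(sizes: dict, shared: set):
    """Hypothetical helper: lists of paths per request, or None if not reviewable."""
    if len(sizes) > MAX_FILES:
        return None
    if sum(sizes.values()) <= SINGLE_REQUEST:
        return [sorted(sizes)]
    # Manifests, hooks and MCP config repeat in every part and use up room.
    common = sorted(p for p in sizes if p in shared)
    room = PART_SIZE - sum(sizes[p] for p in common)
    if room < 0:
        return None
    parts, current, used = [], [], 0
    # Assumption: greedy fill in path order.
    for path in sorted(set(sizes) - set(common)):
        size = sizes[path]
        if size > room:
            return None  # one file is too big for any part
        if used + size > room:
            parts.append(common + current)
            current, used = [], 0
        current.append(path)
        used += size
    parts.append(common + current)
    return parts if len(parts) <= MAX_PARTS else None


sizes = {".mcp.json": 1_000, "a.txt": 900_000, "b.txt": 900_000}
print(plan_parts(sizes, {".mcp.json"}))
# [['.mcp.json', 'a.txt'], ['.mcp.json', 'b.txt']]
```

Here `a.txt` and `b.txt` never share a request, which is the cross-part blind
spot step 3 describes.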

## Usage

> **Always pin to a commit SHA, never `@main`.** See `../validate-plugins/RELEASING.md`.

```yaml
# .github/workflows/scan-plugins.yml
name: Scan Plugins
on:
  pull_request:
    paths:
      - '.claude-plugin/**'

jobs:
  scan:
    runs-on: ubuntu-latest
    permissions:
      contents: read
      id-token: write   # only needed for the WIF auth path
    steps:
      - uses: actions/checkout@v4
        with:
          fetch-depth: 0
      - uses: anthropics/claude-plugins-community/.github/actions/scan-plugins@<PINNED-SHA>
        with:
          # Auth: EITHER a static key …
          anthropic-api-key: ${{ secrets.ANTHROPIC_API_KEY }}
          # … OR Workload Identity Federation (no static key; needs
          # id-token: write above). Set one or the other, not both.
          # anthropic-federation-rule-id: fdrl_...
          # anthropic-organization-id: <org-uuid>
          # anthropic-service-account-id: svac_...
          # fail-on-findings: "true"   # uncomment to hard-block
```

## Inputs

| Input | Default | Description |
|---|---|---|
| `anthropic-api-key` | `""` | static key. If neither this nor `anthropic-federation-rule-id` is set, the AI review is skipped (graceful no-op); the static pin check still runs |
| `anthropic-federation-rule-id` | `""` | WIF rule ID (`fdrl_...`). When set, the action mints a GitHub OIDC token and exchanges it. Requires `permissions: id-token: write` on the calling job |
| `anthropic-organization-id` | `""` | required when `anthropic-federation-rule-id` is set |
| `anthropic-service-account-id` | `""` | required when `anthropic-federation-rule-id` is set |
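| `marketplace-path` | `.claude-plugin/marketplace.json` | marketplace file whose external entries are scanned |
| `base-ref` | PR base / push `before` / `origin/main` | ref to compare against when finding changed entries |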
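| `fail-on-findings` | `false` | if true, `passes:false` fails the job, and so does an entry that could not be reviewed ("not assessed") |
| `fail-on-unpinned-autoexec` | `false` | if true, any non-waived floating launcher fails the job |
| `launch-shape-waivers` | see `action.yml` | repo-local file of package-grained waivers for the pin check |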
| `scan-all-external` | `false` | nightly full-sweep mode |
| `policy-prompt` | bundled `policy/prompt.md` | override with a repo-local file |
| `allowed-hosts` | `github.com gitlab.com bitbucket.org` | SSRF allowlist |
| `model` | `claude-opus-4-8` | model that reviews each plugin |
| `scan-timeout-secs` | `300` | timeout for each request; a large plugin takes several |
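
To show what `allowed-hosts` guards against, here is a sketch of an exact-host
check against the space-separated list.
`host_allowed` and the URLs are hypothetical, and the real check is the one
shared with `validate-plugins`.

```python
from urllib.parse import urlsplit

DEFAULT_HOSTS = "github.com gitlab.com bitbucket.org"


def host_allowed(url: str, allowed_hosts: str = DEFAULT_HOSTS) -> bool:
    parts = urlsplit(url)
    # Compare the parsed hostname exactly, not a substring of the URL.
    return parts.hostname in allowed_hosts.split()


print(host_allowed("https://github.com/acme/plugin"))          # True
print(host_allowed("https://github.com@evil.example/plugin"))  # False
```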

## Outputs

| Output | Description |
|---|---|
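| `scanned` | JSON array of full verdicts `{name, passes, summary, violations, may_make_external_network_calls, may_download_additional_software}`, plus the pin-check fields `unpinned_autoexec_runtime`/`unpinned_autoexec_specs` |
| `pin-scanned` | static pin-check results, including `assessed` and `unpinned_autoexec_runtime`/`unpinned_autoexec_specs` |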
| `failed` | JSON array of plugin names with `passes:false` |
| `result` | `pass` / `fail` / `skipped` |
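
A later step can act on `scanned`, for example to route plugins that pass but
carry a flag to a human reviewer. A sketch, assuming the two `may_*` fields
are booleans; `needs_human_review` and the sample entries are hypothetical.

```python
import json

FLAGS = ("may_make_external_network_calls", "may_download_additional_software")


def needs_human_review(scanned: str) -> list:
    """Hypothetical helper: names of passing plugins with at least one flag."""
    # Assumption: both flags are booleans.
    return [
        v["name"]
        for v in json.loads(scanned or "[]")
        if v["passes"] and any(v[flag] for flag in FLAGS)
    ]


# Hypothetical verdicts, trimmed to the fields used above.
sample = json.dumps([
    {"name": "a", "passes": True, FLAGS[0]: True, FLAGS[1]: False},
    {"name": "b", "passes": True, FLAGS[0]: False, FLAGS[1]: False},
    {"name": "c", "passes": False, FLAGS[0]: True, FLAGS[1]: True},
])
print(needs_human_review(sample))  # ['a']
```

Failing plugins are left out because they already appear in `failed`.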

## Isolation note

This runs as a step inside the calling job, so it shares that job's
`GITHUB_TOKEN`. The model has no tools, so text in a plugin can at most change
that plugin's own verdict; the policy prompt, a strict check of the answer's
shape and human review are the limits on that. For repos accepting fully
untrusted submissions, run this action in a separate job with
`permissions: {}` for stronger isolation (the WIF auth path still needs
`id-token: write`). The usage example above already grants only
`contents: read`, plus `id-token: write` for WIF.
