# validate-plugins

Canonical CI validation for Claude plugin marketplace repositories. A single
composite action runs every check and is designed to drop into any `*-plugins`
repo unchanged.

## Design: zero schema maintenance

The source of truth for the marketplace/plugin schema is the Zod definition
inside `@anthropic-ai/claude-code`. This action installs that package fresh on
every run and uses `claude plugin validate` as the canonical correctness check
(step 20). There is **no vendored or fetched JSON Schema** to keep in sync.

On top of canonical correctness, step 11 applies a static set of
**security/policy invariants** (I1–I9) that are intentionally stricter than the
canonical schema. These do not track upstream — they are this org's policy floor.

| Layer | Step | Tracks upstream? |
|---|---|---|
| Canonical schema | 20: `claude plugin validate` | Yes — fresh CLI install each run |
| Security/policy | 11: invariants I1–I9 | No — static by design |
| Per-plugin quality | 30/40/41: clone/validate/aux-parse | Yes — uses same CLI |
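
A minimal sketch of the canonical layer shows why no schema file is involved:
install the CLI, then let it validate. The helper name `canonical_check` is
hypothetical, and the global `npm install -g` is an assumption about how the CLI
gets onto `PATH`; the action's own install step may differ.

```bash
#!/usr/bin/env bash
# Hypothetical helper: install a chosen CLI version, then run the canonical check.
canonical_check() {
  local cli_version="$1" manifest="$2"
  # Assumption: a global npm install makes `claude` available on PATH.
  npm install -g "@anthropic-ai/claude-code@${cli_version}" || return 1
  # The schema ships inside the CLI, so only the manifest path is passed.
  claude plugin validate "$manifest"
}
```

Usage: `canonical_check latest .claude-plugin/marketplace.json`. Under this
sketch, changing the CLI version is the only action needed to pick up a new schema.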

## What it checks

| Step | Scope | Check |
|---|---|---|
| **11 invariants** | full marketplace | I1–I9 hardening rules (sort, dups, desc bounds, https-only, SHA-pin required, filename match, no-direct-edit, vendored-path-exists, no shell metacharacters) |
| **20 cli-marketplace** | full marketplace | `claude plugin validate <marketplace.json>` (the canonical schema check) |
| **30 cli-external** | changed entries (or all, if `validate-all-external`) | Clone each external plugin at its pinned SHA. For entries that ship a `plugin.json`, run `claude plugin validate` against it; this is exactly as strict as the CLI, so extra keys fail. For `strict:false` (skills-only) entries with no `plugin.json`, synthesize a minimal manifest (mirroring how the marketplace loads them) and validate that instead of failing on the missing manifest. |
| **40 cli-local** | changed folders | `claude plugin validate` on each in-repo plugin folder the PR touched |
| **41 aux-files** | changed folders | JSON-parse `.mcp.json` / `.lsp.json` / `hooks/hooks.json` (the runtime always probes these files, and malformed JSON crashes it) |
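
Step 41 could be approximated as follows. This is a sketch, not the action's
script: `check_aux_files` is a hypothetical name, and both the use of `jq empty`
as the parser and skipping absent files are assumptions.

```bash
#!/usr/bin/env bash
# Hypothetical helper: fail if any aux file in a plugin folder is malformed JSON.
check_aux_files() {
  local folder="$1" rel rc=0
  for rel in .mcp.json .lsp.json hooks/hooks.json; do
    # Assumption: an absent file is fine; only present files are parsed.
    [ -f "$folder/$rel" ] || continue
    # `jq empty` parses its input, prints nothing, and fails on a syntax error.
    if ! jq empty < "$folder/$rel" 2>/dev/null; then
      echo "malformed JSON: $folder/$rel" >&2
      rc=1
    fi
  done
  return "$rc"
}
```

The loop keeps going after a failure so that one run reports every bad file.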

Steps 11/20 always run on the full file. Steps 30/40/41 are diff-gated to keep
PR CI fast; step 30 has a `validate-all-external` mode for nightly drift detection.
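
As a rough illustration of diff-gating, changed file paths can be reduced to the
set of plugin folders they belong to. The helper `changed_plugin_folders` is
hypothetical and handles a `plugins/<name>/` layout only.

```bash
#!/usr/bin/env bash
# Hypothetical helper: read changed paths on stdin, print unique plugin folders.
changed_plugin_folders() {
  # Only paths under plugins/<name>/ are kept.
  # Paths outside that prefix are dropped by `sed -n ... p`.
  sed -n 's|^\(plugins/[^/][^/]*\)/.*|\1|p' | sort -u
}
```

Usage: `git diff --name-only "$BASE_REF"...HEAD | changed_plugin_folders`. The
three-dot form diffs against the merge base, which needs
history that a shallow checkout may lack.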

## Usage

> **Always pin to a commit SHA, never `@main`.** See [RELEASING.md](RELEASING.md).

### PR validation

```yaml
# .github/workflows/validate-plugins.yml
name: Validate Plugins
on:
  pull_request:
    paths:
      - '.claude-plugin/**'
      - 'plugins/**'
      - '*/.claude-plugin/**'
      - '*/agents/**'
      - '*/skills/**'
      - '*/commands/**'

jobs:
  validate:
    runs-on: ubuntu-latest
    permissions:
      contents: read
    steps:
      - uses: actions/checkout@v4
        with:
          fetch-depth: 0
      - uses: anthropics/claude-plugins-community/.github/actions/validate-plugins@<PINNED-SHA>
        with:
          marketplace-path: .claude-plugin/marketplace.json
          claude-cli-version: "<PINNED-VERSION>" # required pin, see Inputs
```

### Nightly drift detection

Catches external repos that were deleted, or force-pushed so that the pinned SHA
is no longer available.

```yaml
# .github/workflows/validate-plugins-nightly.yml
name: Validate Plugins (nightly drift check)
on:
  schedule:
    - cron: '23 7 * * *'
  workflow_dispatch:

jobs:
  drift:
    runs-on: ubuntu-latest
    permissions:
      contents: read
    steps:
      - uses: actions/checkout@v4
        with:
          fetch-depth: 0
      - uses: anthropics/claude-plugins-community/.github/actions/validate-plugins@<PINNED-SHA>
        with:
          validate-all-external: "true"
          skip-local-folders: "true"
          claude-cli-version: "<PINNED-VERSION>" # required pin, see Inputs
```

### Per-file repos

Repos that store one entry per file (e.g. `.claude-plugin/plugins/<name>.json`):

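```yaml
      - uses: anthropics/claude-plugins-community/.github/actions/validate-plugins@<PINNED-SHA>
        with:
          marketplace-path: .claude-plugin/marketplace.json
          entries-dir: .claude-plugin/plugins
          claude-cli-version: "<PINNED-VERSION>" # required pin, see Inputs
```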
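
Setting `entries-dir` enables I6, which ties each filename to its `name` field.
A minimal sketch of that rule, assuming `jq` is available (`check_i6` and its
message format are hypothetical):

```bash
#!/usr/bin/env bash
# Hypothetical helper: every <x>.json in the directory must have .name == "x".
check_i6() {
  local dir="$1" file expected actual rc=0
  for file in "$dir"/*.json; do
    # An unmatched glob stays literal, so skip it when the directory is empty.
    [ -e "$file" ] || continue
    expected="$(basename "$file" .json)"
    actual="$(jq -r '.name' < "$file")"
    if [ "$actual" != "$expected" ]; then
      echo "I6: $file has name '$actual', expected '$expected'" >&2
      rc=1
    fi
  done
  return "$rc"
}
```

Usage: `check_i6 .claude-plugin/plugins`.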

## Inputs

| Input | Default | Notes |
|---|---|---|
| `marketplace-path` | `.claude-plugin/marketplace.json` | path to the marketplace file to validate |
| `entries-dir` | `""` | set for per-file repos; enables I6/I7 |
| `base-ref` | PR base / push `before` / `origin/main` | diff base for change detection |
| `warn-invariants` | `"I1 I3 I5 I8"` | invariant codes treated as WARN instead of ERROR |
| `sha-exempt` | `""` | plugin names allowed to omit `source.sha` (I5); malformed SHAs still fail. Use the same list on `bump-plugin-shas` |
| `command-exempt` | `""` | plugin names allowed to use a `{"source":"command"}` source; listed names skip I5 and step 30, and `source.command` must be plain space-separated words of `[A-Za-z0-9._/=:-]` (I9). Unlisted command sources still fail |
| `scope-errors-to-changed` | `false` | when `true`, a per-entry invariant violation (I3-I6, I8-I11) on an entry the PR did **not** change is downgraded ERROR→WARNING, so a preexisting base-branch defect can't block an unrelated PR; the entry-name-less whole-marketplace invariants (I1/I2/I7) always error. Defeated by `fail-on-warnings`. |
| `skip-external` | `false` | disable step 30 |
| `skip-local-folders` | `false` | disable steps 40/41 |
| `fail-on-warnings` | `false` | treat warnings as failures (steps 11/20/40) |
| `validate-all-external` | `false` | step 30 scans all external entries (nightly drift) |
| `claude-cli-version` | `latest` | **Consumers MUST pin a version** and let Renovate/Dependabot bump it. `latest` is only a fallback. |
| `external-timeout-secs` | `120` | per-plugin clone+validate timeout |
| `allowed-hosts` | `github.com gitlab.com bitbucket.org` | SSRF allowlist for clone hosts |
| `npm-registry` | `""` | optional internal npm mirror |
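
Three inputs interact to decide whether an invariant violation fails the run.
One reading of the table is sketched here; `effective_outcome` and the
environment variable names are hypothetical.

```bash
#!/usr/bin/env bash
# Hypothetical helper: print "fail" or "warn" for one invariant violation.
# $1 = invariant code, $2 = "true" if the PR changed the offending entry.
# The three environment variable names below are placeholders for illustration.
effective_outcome() {
  local code="$1" changed="$2" outcome=fail
  local warn_list="${WARN_INVARIANTS-I1 I3 I5 I8}"

  # warn-invariants: the padding spaces stop "I1" from matching "I10" or "I11".
  case " $warn_list " in *" $code "*) outcome=warn ;; esac

  # scope-errors-to-changed: downgrade per-entry codes on untouched entries.
  if [ "${SCOPE_ERRORS_TO_CHANGED:-false}" = true ] && [ "$changed" != true ]; then
    case "$code" in
      I1|I2|I7) ;;          # whole-marketplace codes are left as they are
      *) outcome=warn ;;
    esac
  fi

  # fail-on-warnings is applied last, so it overrides both downgrades.
  if [ "${FAIL_ON_WARNINGS:-false}" = true ]; then outcome=fail; fi
  echo "$outcome"
}
```

For example, `SCOPE_ERRORS_TO_CHANGED=true effective_outcome I4 false` prints
`warn`, while the same call for `I2` prints `fail`.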

## Outputs

| Output | Notes |
|---|---|
| `changed-entries` | JSON array of entry names |
| `changed-external` | JSON array of `{name, source, strict}`; `strict` is `false` only when explicitly set, and an absent or null value is treated as strict |
| `changed-folders` | JSON array of folder paths |
| `result` | `pass` / `fail` |
| `report-path` | markdown report path |
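
A downstream step that reads `changed-external` has to preserve the "absent or
null means strict" rule. A minimal sketch with `jq`, where `strict_entry_names`
and the `CHANGED_EXTERNAL` variable are hypothetical:

```bash
#!/usr/bin/env bash
# Hypothetical helper: read the changed-external JSON array on stdin and print
# the names of entries that should be treated as strict.
strict_entry_names() {
  # Only an explicit `false` is non-strict; true, null, and absent all pass.
  jq -r '.[] | select(.strict != false) | .name'
}
```

Usage: `printf '%s' "$CHANGED_EXTERNAL" | strict_entry_names`. The comparison
avoids `.strict // true`, because jq's `//` operator treats `false` like `null`
and would mark every entry as strict.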

## Invariants reference

The invariants are shape-agnostic: they apply to whichever fields are present on
`source`, so new source kinds added by the CLI are hardened automatically.

| # | Rule |
|---|---|
| I1 | `plugins[]` is alpha-sorted by `name` |
| I2 | No duplicate `name` values |
| I3 | `description` is 10–2000 chars, no leading/trailing whitespace |
| I4 | `source.url`/`source.repo` matches `^https://[A-Za-z0-9./_-]+$` or `owner/repo` |
| I5 | Every external source has a 40-char lowercase hex `sha` |
| I6 | (per-file) `plugins/<x>.json` has `.name == "x"` |
| I7 | (per-file) PR does not edit assembled `marketplace.json` directly |
| I8 | Vendored `source` path exists and contains `.claude-plugin/plugin.json` |
| I9 | All string fields under `source` contain no shell metacharacters |
| I10 | `name`/`description` contain no hidden Unicode characters (zero-width, BOM, bidi controls) |
| I11 | `name` matches `^[a-z0-9][a-z0-9-]{1,63}$` |
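
The pattern-based rules can be tried out directly in Bash. In this sketch the
function names are hypothetical, the I4 URL and I11 patterns are copied from the
table, and the I4 check covers only the URL form, not `owner/repo`. The last
check follows the `command-exempt` rule under Inputs.

```bash
#!/usr/bin/env bash
# Byte-wise ranges, so [a-z] cannot match other letters in some locales.
export LC_ALL=C

# I4: the https URL form.
check_i4() {
  local url_re='^https://[A-Za-z0-9./_-]+$'
  [[ $1 =~ $url_re ]]
}

# I5: exactly 40 lowercase hex characters.
check_i5() {
  local re='^[0-9a-f]{40}$'
  [[ $1 =~ $re ]]
}

# I11: 2 to 64 characters, not starting with a hyphen.
check_i11() {
  local re='^[a-z0-9][a-z0-9-]{1,63}$'
  [[ $1 =~ $re ]]
}

# I9 for command-exempt entries: plain space-separated words.
check_command() {
  local re='^[A-Za-z0-9._/=:-]+( [A-Za-z0-9._/=:-]+)*$'
  [[ $1 =~ $re ]]
}
```

Each function reports through its exit status, e.g.
`check_i11 "My_Plugin" || echo "I11 violated"`.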

## Security model

- External plugin validation (step 30) clones into an isolated temp directory,
  checks out the exact pinned SHA, and runs only `claude plugin validate`
  (a static manifest check). **No code from the cloned repo is executed.**
- For a `strict:false` entry with no `plugin.json`, step 30 writes a synthesized
  minimal manifest into the isolated clone dir (via `jq -n`, a system tool)
  before validating. Nothing from the cloned repo is read or run to produce it,
  and the clone dir is discarded after validation.
- **SSRF guard:** before any clone, the URL host is checked against
  `allowed-hosts`. Bare IP addresses are always rejected.
- All contributor-controlled values (`url`, `repo`, `sha`, `path`) are
  re-validated with `assert_safe_*` helpers immediately before shell use, in
  addition to invariant checks. Every interpolation is double-quoted and `--`
  end-of-options markers are used on all git invocations.
- The consuming workflow should set `permissions: contents: read`.
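
The step 30 safeguards above can be sketched as follows. Both function
names are hypothetical stand-ins (they are not the action's `assert_safe_*`
helpers).

```bash
#!/usr/bin/env bash
export LC_ALL=C

# Hypothetical SSRF guard: https only, no bare IPs, exact allowlist match.
host_allowed() {
  local url="$1" host allowed
  local -a hosts
  host="${url#https://}"
  if [ "$host" = "$url" ]; then return 1; fi   # not an https URL
  host="${host%%/*}"
  # Digits-and-dots or bracketed hosts are rejected even if allowlisted.
  if [[ $host =~ ^[0-9.]+$ || $host == \[* ]]; then return 1; fi
  read -r -a hosts <<< "$ALLOWED_HOSTS"
  for allowed in "${hosts[@]}"; do
    if [ "$host" = "$allowed" ]; then return 0; fi
  done
  return 1
}

# Hypothetical clone: re-validate inputs, then check out the exact pinned SHA.
clone_pinned() {
  local url="$1" sha="$2" dir="$3" sha_re='^[0-9a-f]{40}$'
  host_allowed "$url" || return 1
  [[ $sha =~ $sha_re ]] || return 1
  # `--` stops git from reading the URL as an option.
  git clone --quiet --no-checkout -- "$url" "$dir" || return 1
  # The trailing `--` marks the SHA as a revision rather than a path.
  git -C "$dir" checkout --quiet "$sha" --
}
```

Exact matching matters: a prefix or substring test could accept hosts such as
`github.com.example.net` or `github.com@example.net`.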

## Running locally

```bash
export ACTION_PATH=.github/actions/validate-plugins
export VALIDATE_TMP=/tmp/validate-plugins
export BASE_REF=origin/main
export MARKETPLACE_PATH=.claude-plugin/marketplace.json
export ALLOWED_HOSTS="github.com gitlab.com bitbucket.org"
mkdir -p "$VALIDATE_TMP"

# Run in numeric order: change detection first, report last.
# Steps 20/30/40 run `claude plugin validate` (assumes the CLI is available).
bash "$ACTION_PATH/scripts/00-detect-changes.sh"
bash "$ACTION_PATH/scripts/11-validate-invariants.sh"
bash "$ACTION_PATH/scripts/20-validate-cli-marketplace.sh"
bash "$ACTION_PATH/scripts/30-validate-cli-external.sh"
bash "$ACTION_PATH/scripts/40-validate-cli-local.sh"
bash "$ACTION_PATH/scripts/41-validate-aux-files.sh"
bash "$ACTION_PATH/scripts/90-report.sh"
```
