# Releasing

Consumers of this action **must pin to a full commit SHA**, not `@main` or a
tag. Branches and tags are mutable refs: anyone who can push to this repo can
move one and run arbitrary code in the CI of every consumer that tracks it.
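
A minimal local sketch of the risk, using a throwaway repo. The file name
`action.yml`, its contents, the `v1` tag, and the `demo` identity are
placeholders for illustration only.

```shell
set -eu

# Throwaway repo with a placeholder identity (hypothetical values).
repo=$(mktemp -d)
git init -q "$repo"
git -C "$repo" config user.name demo
git -C "$repo" config user.email demo@example.com

# First commit: the version a consumer reviewed. Record its SHA and tag it.
echo "reviewed" > "$repo/action.yml"
git -C "$repo" add action.yml
git -C "$repo" commit -q -m "reviewed version"
pinned_sha=$(git -C "$repo" rev-parse HEAD)
git -C "$repo" tag v1

# Second commit: different content, with the same tag forced onto it.
echo "replaced" > "$repo/action.yml"
git -C "$repo" commit -q -a -m "replaced version"
git -C "$repo" tag -f v1 > /dev/null

# Read the file through each kind of ref.
via_tag=$(git -C "$repo" show v1:action.yml)
via_sha=$(git -C "$repo" show "${pinned_sha}:action.yml")
echo "via tag: $via_tag"   # via tag: replaced
echo "via SHA: $via_sha"   # via SHA: reviewed

rm -rf "$repo"
```

The tag name stays the same while the content behind it changes; the SHA still
names the reviewed commit.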

## Cutting a release

1. Merge changes to `main`.
2. Check out and pull `main`, then note the merge commit SHA: `git rev-parse HEAD`.
3. Tag it: `git tag -a validate-plugins/vX.Y.Z -m "..." <SHA> && git push origin --tags`.
4. Update the "current SHA" line in the README usage block.
5. Open a PR against each consuming repo to bump its pinned SHA.
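
Steps 2 and 3 can be sketched as a shell function. `tag_release` is a
hypothetical helper, not part of this repo. It assumes the tip of `main` on
`origin` is the commit you want to release, and it pushes only the new tag
instead of using `--tags`.

```shell
# Hypothetical helper: tag the tip of origin's main and print its SHA.
# Usage: tag_release X.Y.Z "tag message"
tag_release() {
  version=$1
  message=$2

  # Reject anything that is not a plain X.Y.Z version.
  if ! printf '%s\n' "$version" | grep -Eq '^[0-9]+\.[0-9]+\.[0-9]+$'; then
    echo "version must look like X.Y.Z" >&2
    return 1
  fi
  tag="validate-plugins/v${version}"

  # Assumption: nothing else has merged since the release commit.
  # Reading FETCH_HEAD avoids tagging a stale local checkout.
  git fetch -q origin main || return 1
  sha=$(git rev-parse FETCH_HEAD) || return 1

  # Create the annotated tag and push that single ref.
  git tag -a "$tag" -m "$message" "$sha" || return 1
  git push -q origin "refs/tags/${tag}" || return 1

  printf '%s\n' "$sha"
}
```

The printed SHA is the value to use in steps 4 and 5. Pushing one ref keeps
unrelated local tags from being published by accident.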

## Consumer pinning

```yaml
# Correct
- uses: anthropics/claude-plugins-community/.github/actions/validate-plugins@2b3c4d5e6f7a8b9c0d1e2f3a4b5c6d7e8f9a0b1c

# Wrong: mutable refs (branch or tag), do not ship these
- uses: anthropics/claude-plugins-community/.github/actions/validate-plugins@main
- uses: anthropics/claude-plugins-community/.github/actions/validate-plugins@v1
```
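
One way to enforce this in a consuming repo is a text check over its workflow
files. `check_pins` is a hypothetical helper; this sketch assumes unquoted,
single-line `uses:` values and 40-character lowercase hex SHAs.

```shell
# Hypothetical helper: fail if any validate-plugins `uses:` line is not
# pinned to a 40-character SHA. Assumes unquoted, single-line values.
check_pins() {
  # The first grep selects the relevant lines (/dev/null forces file names
  # into the output); the second drops the ones that are correctly pinned.
  bad=$(grep -En '^[[:space:]]*(-[[:space:]]+)?uses:.*validate-plugins@' /dev/null "$@" \
    | grep -Ev 'uses:[[:space:]]*[^[:space:]]*validate-plugins@[0-9a-f]{40}([[:space:]]|$)' \
    || true)

  if [ -n "$bad" ]; then
    printf 'not pinned to a full SHA:\n%s\n' "$bad" >&2
    return 1
  fi
}
```

Run it as `check_pins .github/workflows/*.yml`. It checks only the shape of the
ref, not that the SHA belongs to a released commit.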

The tag exists for human reference only. The `uses:` line takes the SHA.
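
Release tags are annotated (`git tag -a`), so `git rev-parse <tag>` returns the
SHA of the tag object, not the commit. A minimal sketch of turning a tag into a
pinned `uses:` line; `uses_line` is a hypothetical helper, the trailing tag
comment is an assumed convention, and the tag is assumed to be fetched locally.

```shell
# Hypothetical helper: print a pinned `uses:` line for a local release tag.
# Usage: uses_line validate-plugins/vX.Y.Z
uses_line() {
  action='anthropics/claude-plugins-community/.github/actions/validate-plugins'

  # ^{commit} peels the annotated tag down to the commit it points at.
  sha=$(git rev-parse --verify --quiet "refs/tags/${1}^{commit}") || {
    echo "unknown tag: $1" >&2
    return 1
  }

  # Assumed convention: keep the tag as a YAML comment for human readers.
  printf '%s\n' "- uses: ${action}@${sha} # ${1}"
}
```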
